# Linear × Claude Managed Agents has moved

This example now lives in the Claude Quickstarts repo:

**[claude-quickstarts/managed-agents/linear](https://github.com/anthropics/claude-quickstarts/tree/main/managed-agents/linear)**

It is a runnable app rather than a notebook, and runnable apps belong in [claude-quickstarts](https://github.com/anthropics/claude-quickstarts). This repo keeps the notebook demos.

## If you set up the old version

The bridge between Linear and Claude Managed Agents works the same way. Four things changed in the move:

- The agent and environment are defined in `agents/linear-assistant/*.yaml` and created with `./agents/setup.sh` and the [`ant` CLI](https://platform.claude.com/docs/en/cli-sdks-libraries/cli/quickstart). `bun run setup` is gone.
- The Anthropic webhook route is `/managed-agents/webhook`, not `/cma-webhook`. Update the endpoint URL in Claude Console → Manage → Webhooks.
- Configuration is read from `.env`, not `.env.local`.
- The first Linear workspace to install the agent owns the bridge. Installs from any other workspace are refused unless that workspace is listed in `LINEAR_ALLOWED_ORG_IDS`. The old version accepted an install from any workspace that could reach the server.
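
The ownership rule in the last item is the one change that can refuse an install the old version accepted. Here is a minimal sketch of that rule, not the quickstart's actual code. `LINEAR_ALLOWED_ORG_IDS` is a comma-separated list of organization IDs. With it unset, the first workspace to install is the only one the bridge serves. Setting it pins that choice or serves more than one workspace. `parseAllowedOrgIds`, `InstallGate`, `tryInstall`, and the `org-*` IDs are hypothetical names.

```typescript
// Hypothetical helper. The variable holds comma-separated IDs.
function parseAllowedOrgIds(raw: string | undefined): Set<string> {
  const ids = (raw ?? "")
    .split(",")
    .map((id) => id.trim())
    .filter((id) => id.length > 0); // drop blanks from stray commas
  return new Set(ids);
}

// Hypothetical class. The owner is kept in memory only for illustration.
class InstallGate {
  private ownerOrgId: string | null = null;
  private readonly allowed: Set<string>;

  constructor(allowedOrgIds: string | undefined) {
    this.allowed = parseAllowedOrgIds(allowedOrgIds);
  }

  // Returns true if the install is accepted, false if it is refused.
  tryInstall(orgId: string): boolean {
    if (this.allowed.size > 0) {
      return this.allowed.has(orgId); // the list pins which workspaces are served
    }
    if (this.ownerOrgId === null) {
      this.ownerOrgId = orgId; // the first workspace becomes the owner
      return true;
    }
    // With no list, an install from a different workspace is refused.
    return orgId === this.ownerOrgId;
  }
}

// LINEAR_ALLOWED_ORG_IDS unset.
const gate = new InstallGate(undefined);
console.log(gate.tryInstall("org-a")); // true: first install, now the owner
console.log(gate.tryInstall("org-c")); // false: a different workspace

// "org-a,org-b" stands in for the value of LINEAR_ALLOWED_ORG_IDS.
const listedGate = new InstallGate("org-a,org-b");
console.log(listedGate.tryInstall("org-a")); // true: listed
console.log(listedGate.tryInstall("org-b")); // true: listed
console.log(listedGate.tryInstall("org-c")); // false: not listed
```

A real server would need to persist the owner. With the in-memory field used in this sketch, a restart would hand ownership to whichever workspace installs next.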

The last version of the code that lived here is at [`a97b9a2`](https://github.com/anthropics/claude-cookbooks/tree/a97b9a2dc300635f0c26b5e05d0b54bbe0279ee5/managed_agents/linear).
